# Your account
Source: https://claude.com/docs/government/account/overview

Check your own account details, usage limits, and active sessions in the Claude for Government web portal.

> **Who this is for:** Anyone with a Claude for Government account.

The Account portal is where you view your own details; it is not where you manage other people. Nothing you do here affects any other user. To open the web portal, go to your agency's Claude for Government address followed by `/gateway` in a browser. You work with Claude itself in a Claude app, such as Claude Desktop, not in this portal.

If you are a regular user with no administrative role, you land in the Account portal immediately after signing in, and it is the only part of the web portal you will see.

> **For organization owners:** You land in the organization admin area instead when you sign in. You can reach your own account pages at any time from the **Switch to user view** link in the page footer.
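
If you are preparing a bookmark or a help desk link, the following minimal sketch shows how the portal address is formed from your agency's address plus `/gateway`. The `portal_url` helper and the `claude.agency.example` address are hypothetical; use the address your agency gave you.

```python
def portal_url(agency_address: str) -> str:
    """Hypothetical helper: return the web portal URL for an agency address."""
    # Drop any trailing slash so the result does not contain "//gateway".
    return agency_address.rstrip("/") + "/gateway"


# Assumption: placeholder address, not a real Claude for Government host.
print(portal_url("https://claude.agency.example"))
# prints https://claude.agency.example/gateway
```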

## What's here

Video: Your account, usage limits, and getting help (1 min 16 s). Narrated with an AI-generated voice, with on-screen captions.

> **Transcript**
>
> Your account pages are in the web portal. In a browser, open your agency's Claude for Government address followed by /gateway, and sign in. Account shows who you are and what access you have.
>
> Usage shows how much of your allowance you have used, and when it resets. If a limit fills, your access pauses until it resets.
>
> Sessions lists every place you are signed in. To sign one out, select Sign out on its row.
>
> In the app, your session ends after a period of inactivity that your agency sets. Claude Desktop then asks you to sign in again.
>
> Select the Sign in again button. Your browser opens. Finish signing in there, and the app reconnects. Your chats stay on your computer.
>
> If something isn't working, your help desk may ask for a diagnostic report. In Claude Desktop, you make one from the Help menu, under Troubleshooting.
>
> Export it to a file, then review it before you attach it to your ticket, so you know what you are sharing.
>
> Ask your organization's owner about your access or allowance, and your IT help desk about the app.

* The [**Account**](/docs/government/account/profile) tab shows your name, email address, organization, role, and seat tier.
* The [**Usage**](/docs/government/account/usage) tab shows how much of your personal allowance you have used and when it next resets.
* The [**Sessions**](/docs/government/account/sessions) tab lists every browser and Claude application where you are currently signed in, with the option to sign any of them out remotely.

## The page footer

At the bottom of every page in this portal you will find your email address and a **Sign out** button. Signing out from the footer ends the session you are currently using. Whether your next sign-in asks for your credentials depends on your agency's single sign-on setup.

> **For organization owners and tenant administrators:** The footer also includes a **Switch to admin view** link that takes you back to the administrative area.

## Make a diagnostic report

If your help desk asks for a diagnostic report, open Claude Desktop, go to **Help > Troubleshooting > Generate Diagnostic Report**, and click **Export to file**. On Windows and Linux, **Help** is in the application menu (☰). Review [what the report contains](/docs/third-party/claude-desktop/installation-troubleshooting#generate-a-diagnostic-report) before you share the file.