# Account
Source: https://claude.com/docs/government/account/profile

Check the email, organization, role, and seat tier on your Claude for Government account, find out who to ask to change each one, and learn what to do if you have no seat.

> **Who this is for:** Anyone with a Claude for Government account.

The **Account** tab shows who you are signed in as and what access you have been given. Your details on this page are read-only.

## What you'll see

The table explains what each field means and who to ask if its value is wrong.

| Field | What it means | Who to ask |
| - | - | - |
| **Email** | The address you sign in with. Your name and email come from your agency's directory. | The team that runs your agency's identity provider or directory |
| **Organization** | The organization you belong to within your agency's [tenant](/docs/government/overview#how-your-deployment-is-organized). Users cannot move themselves between organizations. | Your organization's owner, who can pass the request to a tenant administrator |
| **Role** | What you are allowed to manage. **User** means you can use Claude but cannot administer anything. **Owner** means you can manage your organization's users, seats, and settings. **Primary Owner** is the same as Owner, with a few additional [safeguards](/docs/government/org-admin/users#change-a-role). | Your organization's owner |
| **Seat tier** | How much Claude usage you get (shown on the [Usage](/docs/government/account/usage) tab) and which Claude models you are allowed to use. | Your organization's owner |

## If your seat tier says "No seat assigned"

Without a seat tier, you can sign in and see the portal, but you cannot send messages to Claude, and the [Usage](/docs/government/account/usage) tab shows "No seat tier assigned" instead of your allowance. Ask your organization's owner to assign you a seat.

> **For organization owners:** When you view your own profile with no seat, the page links you straight to **Admin → Users** so you can assign yourself one. Being an owner does not give you a seat by itself, because administrative access and Claude usage are granted separately. Seats can also be [assigned automatically](/docs/government/org-admin/seats#how-seats-are-assigned-automatically).
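
The separation between role and seat tier can be sketched as two independent checks. This is a minimal illustration of the rules on this page, not a Claude for Government API: the `Account` class, its method names, and the `"example-tier"` value are all hypothetical, and the sketch ignores usage allowances and per-tier model access.

```python
from dataclasses import dataclass
from enum import Enum
from typing import Optional


class Role(Enum):
    """The three roles listed on the Account tab."""
    USER = "User"
    OWNER = "Owner"
    PRIMARY_OWNER = "Primary Owner"


@dataclass(frozen=True)
class Account:
    """Hypothetical model of an account, for illustration only."""
    role: Role
    seat_tier: Optional[str]  # None stands for "No seat assigned"

    def can_manage_org(self) -> bool:
        # Administrative access depends only on the role.
        return self.role in (Role.OWNER, Role.PRIMARY_OWNER)

    def can_message_claude(self) -> bool:
        # Depends only on having a seat (assumption: usage limits are ignored).
        return self.seat_tier is not None

    def how_to_get_a_seat(self) -> Optional[str]:
        # Returns None when the account already has a seat.
        if self.can_message_claude():
            return None
        if self.can_manage_org():
            return "Assign yourself a seat in Admin → Users"
        return "Ask your organization's owner"


# An owner with no seat can administer but cannot send messages.
owner = Account(Role.OWNER, seat_tier=None)
# A user with a seat ("example-tier" is a made-up name) is the reverse.
user = Account(Role.USER, seat_tier="example-tier")
```

Neither check reads the other's field, so in this sketch changing someone's role never grants or removes a seat.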