# Sessions
Source: https://claude.com/docs/government/account/sessions

See every place you are signed in to Claude for Government, sign any of them out, and check how long sessions last and what ends them.

> **Who this is for:** Anyone with a Claude for Government account.

A session is created each time you sign in, whether that is in a web browser or in one of the Claude applications. The **Sessions** tab in the [web portal](/docs/government/account/overview) lists your active sessions and lets you sign out of any of them remotely.

## What each row shows

Each row is one active sign-in and shows which kind of application it is for, how it was established, and when it started. The session you are using right now is labeled **this session**. A session can be established in several ways, including these:

* **Single sign-on** means you authenticated through your agency's identity provider.
* **Device pairing** means a sign-in from a Claude application was approved in a browser, linking that application to your account.
* **Email link** means a one-time link sent to your inbox was used to sign in. Only Primary Owners and tenant administrators can [sign in this way](/docs/government/tenant-admin/identity-and-access#emailed-sign-in-link).

## What is not shown

The list does not include IP addresses, locations, device names, or browser details. You can tell a browser session from an application session and you can see when each one started, but you cannot tell two browser sessions apart by device.

## How long sessions last

A session expires after a period of inactivity, and the browser tab or application then prompts you to sign in again. Your agency or organization can change that period with the [**Session idle timeout**](/docs/government/config/settings#session-idle-timeout) setting.

Your agency or organization can set a [maximum session length](/docs/government/config/settings#maximum-session-length) in addition to the idle timeout. When a session reaches that length, it expires even if you have been using it the whole time, and the browser tab or application prompts you to sign in again. Sessions that expire either way drop off this list automatically.
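
A minimal sketch of how the two limits interact, assuming the session ends at whichever deadline comes first. The function name, its parameters, and the 30-minute and 8-hour values are hypothetical; they are not the service's code or its default settings.

```python
from datetime import datetime, timedelta
from typing import Optional


def session_expires_at(
    started_at: datetime,
    last_activity_at: datetime,
    idle_timeout: timedelta,
    max_length: Optional[timedelta] = None,
) -> datetime:
    """Hypothetical helper: return when a session expires."""
    # The idle deadline moves forward with each new activity.
    idle_deadline = last_activity_at + idle_timeout
    if max_length is None:
        # No maximum session length is set, so only inactivity ends the session.
        return idle_deadline
    # The maximum-length deadline is fixed at sign-in; the earlier deadline wins.
    return min(idle_deadline, started_at + max_length)


# Assumed example values, not product defaults.
start = datetime(2025, 1, 6, 9, 0)
idle = timedelta(minutes=30)
cap = timedelta(hours=8)

print(session_expires_at(start, datetime(2025, 1, 6, 10, 0), idle, cap))   # 2025-01-06 10:30:00
print(session_expires_at(start, datetime(2025, 1, 6, 16, 50), idle, cap))  # 2025-01-06 17:00:00
```

In the second call, activity at 16:50 would push the idle deadline to 17:20, but the maximum length still ends the session at 17:00.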

The web portal warns you before your browser session expires, so that you don't lose unsaved changes. If the idle timeout is near, select **Stay signed in** to keep working. If the maximum session length is near, the warning has no such button, so save your changes before the session ends. After it ends, select **Reload** and sign in to get back to the page you were on.

If neither limit ends your session first, Claude Desktop asks you to sign in again once 30 days have passed since you last signed in to it on that computer.
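
One way to picture this is as a third deadline that applies to Claude Desktop. In this sketch only the 30-day period comes from the rule itself; the function name, its parameters, and the dates are hypothetical.

```python
from datetime import datetime, timedelta
from typing import Optional

DESKTOP_SIGN_IN_PERIOD = timedelta(days=30)


def desktop_next_sign_in(
    last_signed_in_at: datetime,
    idle_deadline: datetime,
    max_deadline: Optional[datetime] = None,
) -> datetime:
    """Hypothetical helper: return when Claude Desktop asks for a new sign-in."""
    # The 30 days count from the last sign-in on that computer, not from last use.
    deadlines = [idle_deadline, last_signed_in_at + DESKTOP_SIGN_IN_PERIOD]
    if max_deadline is not None:
        deadlines.append(max_deadline)
    return min(deadlines)


# Assumed dates: recent activity keeps the idle deadline past day 30.
signed_in = datetime(2025, 3, 1, 9, 0)
print(desktop_next_sign_in(signed_in, datetime(2025, 3, 31, 10, 0)))  # 2025-03-31 09:00:00
```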

Sessions can also end early, for example in these ways:

* You sign one out from the **Sessions** tab.
* You use the **Sign out** button in the page footer, which ends the session you are currently using.
* An administrator signs you out everywhere, which ends every session you have.
* Your agency moves you to another organization, which ends the sessions you already have.
* An administrator deactivates your account or your organization, which immediately invalidates every session you have.

You can have up to six active sessions in each Claude application, such as Claude Desktop, and up to three browser sessions in total. If a new sign-in goes over one of these limits, Claude for Government ends whichever of your sessions of the same kind would expire soonest.
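
A minimal sketch of that rule, using the limits of six and three. The `Session` type, the `kind` values, and the `sign_in` function are hypothetical.

```python
from dataclasses import dataclass
from datetime import datetime

BROWSER_LIMIT = 3  # Browser sessions in total.
APP_LIMIT = 6      # Sessions in each Claude application.


@dataclass(frozen=True)
class Session:
    """Hypothetical session record."""
    id: str
    kind: str  # "browser", or the name of one application.
    expires_at: datetime


def sign_in(sessions: list[Session], new: Session) -> list[Session]:
    """Hypothetical helper: add a session, ending one of the same kind if needed."""
    limit = BROWSER_LIMIT if new.kind == "browser" else APP_LIMIT
    remaining = sessions + [new]
    same_kind = [s for s in remaining if s.kind == new.kind]
    if len(same_kind) > limit:
        # Over the limit: end the session of the same kind that expires soonest.
        remaining.remove(min(same_kind, key=lambda s: s.expires_at))
    return remaining


existing = [
    Session("b1", "browser", datetime(2025, 1, 6, 12, 0)),
    Session("b2", "browser", datetime(2025, 1, 6, 11, 0)),
    Session("b3", "browser", datetime(2025, 1, 6, 13, 0)),
    Session("d1", "desktop", datetime(2025, 1, 6, 10, 0)),
]
after = sign_in(existing, Session("b4", "browser", datetime(2025, 1, 6, 14, 0)))
print([s.id for s in after])  # ['b1', 'b3', 'd1', 'b4']
```

The desktop session `d1` expires earliest overall, but it stays because it is a different kind from the new browser sign-in.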

## Signing out of other sessions

* To end one session, select **Sign out** on its row.
* To end everything except the one you are using, select **Sign out *N* other sessions** below the list.

Neither action affects the session you are currently using. There is no confirmation prompt: sessions are revoked as soon as you select the button.
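
The two actions can be sketched as operations on a set of session IDs. The function names and IDs are hypothetical.

```python
def sign_out_one(active: set[str], current: str, target: str) -> set[str]:
    """Hypothetical helper: end the session on one row."""
    if target == current:
        # Neither action affects the session in use.
        return active
    return active - {target}


def sign_out_others(active: set[str], current: str) -> set[str]:
    """Hypothetical helper: end everything except the session in use."""
    return active & {current}


active = {"s1", "s2", "s3"}
current = "s1"

# N in the button label counts every session except the current one.
n = len(active - {current})
print(f"Sign out {n} other sessions")                # Sign out 2 other sessions
print(sorted(sign_out_one(active, current, "s3")))   # ['s1', 's2']
print(sorted(sign_out_others(active, current)))      # ['s1']
```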

### What actually happens when you sign out another session

The other browser or application is not notified right away. The next time it tries to use that session, the request is refused and it asks for a new sign-in. A request that was already in flight when you revoked the session may finish, but nothing new can start.

Signing out another session from the **Sessions** tab does not end your agency's single sign-on session. If someone at that other computer tries to sign back in, the identity provider may still let them through without asking for a password. If that is a concern (for example, you left a shared computer signed in), sign the session out from the **Sessions** tab first, then contact your agency's identity team to end the single sign-on session.

## If you see a session you don't recognize

Sign it out from the **Sessions** tab right away. To be certain you have cleared everything, select **Sign out *N* other sessions**. If an unrecognized session reappears afterward, or anything else about the list looks wrong, report it to your organization's administrator so they can investigate through your agency's identity system.