# Usage
Source: https://claude.com/docs/government/account/usage

Check how much of your Claude allowance you have used and when it resets, and what to do when you hit a usage limit or your organization runs out of credits.

> **Who this is for:** Anyone with a Claude for Government account.

To check how much of your Claude allowance you have used, sign in to the [web portal](/docs/government/account/overview) in your browser and open the **Usage** tab.

> [!NOTE]
>
> In Claude Desktop 4.23118.0 or later, you can also go to **Settings > Usage**. Under **Your usage limits**, **Current session** is your 5-hour window and **Weekly limit · All models** is your 7-day window.

## How limits work

Your seat tier (the allowance package an administrator has assigned to you) gives you two windows that run at the same time:

* The **5-hour window** limits how much you can use in a short burst.
* The **7-day window** limits how much you can use across a whole week.

Both windows refill automatically on their own schedules, so you never need to do anything to get your allowance back.

Usage is not counted in messages. Each message to Claude consumes an amount of your allowance proportional to how much work it takes to answer. A short question in a new conversation uses very little, while a long conversation or a request that produces a lot of output uses more.

If you cancel or close a response while it is still being written, that message still counts against your allowance. If a request fails because of a problem on the service side before Claude starts responding, the allowance it would have used is given back to you automatically.
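
To make these counting rules concrete, here is a minimal sketch. It assumes each message is charged to both windows and that its cost is already known as a number of abstract units. The names `Usage`, `Outcome`, and `record_message` are hypothetical and are not part of any Claude API.

```python
from dataclasses import dataclass
from enum import Enum, auto


class Outcome(Enum):
    """Hypothetical labels for how a request can end."""
    COMPLETED = auto()
    CANCELLED = auto()               # you stopped or closed the response
    FAILED_BEFORE_RESPONSE = auto()  # service-side failure, nothing written yet


@dataclass
class Usage:
    """Allowance consumed so far, in abstract units (assumption)."""
    five_hour: float = 0.0
    seven_day: float = 0.0


def record_message(usage: Usage, cost: float, outcome: Outcome) -> None:
    """Charge one message to both windows (assumption) unless it is refunded."""
    if outcome is Outcome.FAILED_BEFORE_RESPONSE:
        return  # the allowance is given back, so the net charge is zero
    usage.five_hour += cost
    usage.seven_day += cost


usage = Usage()
record_message(usage, 2.0, Outcome.COMPLETED)
record_message(usage, 3.0, Outcome.CANCELLED)               # still counts
record_message(usage, 4.0, Outcome.FAILED_BEFORE_RESPONSE)  # refunded
print(usage.five_hour, usage.seven_day)  # 5.0 5.0
```

The costs in this example are made up. The point is that the completed and cancelled messages count, while the failed one does not.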

## Usage limit warnings

In Claude Desktop 19.56994.0 or later, you'll see a warning soon after you've used 90% of your 5-hour limit or 75% of your 7-day (weekly) limit. The 5-hour warning can appear as early as 75%. Warnings appear above the message box in Chat, Cowork, and Code. If you reach either limit, the app tells you which one and when it resets.

During a large task, you might reach a limit before you see a warning. These warnings are only for your personal limits. They don't cover your organization's [credit balance or spend cap](#when-a-limit-fills-up).
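
As a rough way to read these thresholds, the sketch below maps a usage percentage to what you might see. The function `warning_state` and its return labels are hypothetical, and it ignores the short delay before a warning actually appears.

```python
# (earliest possible warning, usual warning) as a percentage of each limit
THRESHOLDS = {
    "5-hour": (75, 90),
    "7-day": (75, 75),
}


def warning_state(window: str, used_pct: float) -> str:
    """Hypothetical helper: describe the likely warning state for one window."""
    earliest, usual = THRESHOLDS[window]
    if used_pct >= 100:
        return "limit reached"
    if used_pct >= usual:
        return "warning expected"
    if used_pct >= earliest:
        return "warning possible"
    return "no warning"


print(warning_state("5-hour", 80))  # warning possible
print(warning_state("7-day", 80))   # warning expected
```

During a large task, you might reach a limit without seeing a warning first.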

## When a limit fills up

If **either** window reaches 100%, your Claude access pauses until that window resets. While access is paused, you can still sign in and browse the portal, but you cannot send new messages. A dot marks the **Usage** tab for as long as a limit is full.

The **Usage** tab shows your personal limits only. If you are on a [self-managed seat tier](/docs/government/org-admin/seat-tiers), your organization also draws from a shared credit balance. If that balance runs out, or your organization reaches a spend cap set by your tenant administrator, you cannot send new messages even though neither window on the tab looks full.

Whether the balance is spent or the spend cap is reached, tell your organization owner. A spent balance clears when Anthropic adds credits to the account. A reached spend cap clears when the cap resets or when a tenant administrator raises it.
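
The four conditions in this section that can stop you from sending messages can be sketched as a simple checklist. This is only an illustration: `AccountState`, its fields, and `blocking_reasons` are hypothetical names, not values you can read from the portal or an API.

```python
from dataclasses import dataclass


@dataclass
class AccountState:
    """Hypothetical snapshot of personal and organization limits."""
    five_hour_pct: float
    seven_day_pct: float
    credits_spent: bool = False      # shared balance on a self-managed seat tier
    spend_cap_reached: bool = False  # cap set by a tenant administrator


def blocking_reasons(state: AccountState) -> list[str]:
    """List which of these four conditions block sending; an empty list means none of them applies."""
    reasons = []
    if state.five_hour_pct >= 100:
        reasons.append("5-hour window full: wait for its reset")
    if state.seven_day_pct >= 100:
        reasons.append("7-day window full: wait for its reset")
    if state.credits_spent:
        reasons.append("credit balance spent: tell your organization owner")
    if state.spend_cap_reached:
        reasons.append("spend cap reached: tell your organization owner")
    return reasons


# Both personal windows have room, but the organization is out of credits.
print(blocking_reasons(AccountState(40, 60, credits_spent=True)))
```

Each check is independent, so any one of them is enough to pause new messages.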

## Reading the reset times

The text beneath each window's label shows its state:

* **Resets …** means the window is running.
* **Starts when a message is sent** means no window is running.
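
One way to picture these two states is the minimal sketch below. It assumes a window starts with your first message and ends a fixed length of time later. The function `window_label` and the date format are hypothetical, and the portal may display times differently.

```python
from datetime import datetime, timedelta
from typing import Optional


def window_label(started_at: Optional[datetime], length: timedelta,
                 now: datetime) -> str:
    """Hypothetical helper: return the state text for one window."""
    # Assumption: the window runs from the first message until start + length.
    if started_at is None or now >= started_at + length:
        return "Starts when a message is sent"
    resets_at = started_at + length
    return "Resets " + resets_at.isoformat(sep=" ", timespec="minutes")


first_message = datetime(2025, 1, 6, 9, 0)
five_hours = timedelta(hours=5)

print(window_label(first_message, five_hours, datetime(2025, 1, 6, 11, 0)))
# Resets 2025-01-06 14:00
print(window_label(first_message, five_hours, datetime(2025, 1, 6, 15, 0)))
# Starts when a message is sent
```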

The page does not refresh on its own while you have it open. Select the refresh icon next to **Last updated** to pull the latest figures.

## Make your usage go further

Claude rereads the conversation every time you send a message, so long conversations use up your allowance faster. Here's how to make it last.

* **Finish long work in one sitting.** After a break, your first message in a long conversation can use much more of your allowance than usual. If you don't need the earlier messages, start a new conversation.
* **Start a new conversation for unrelated work.** For example, if you reviewed a contract this morning and need a meeting agenda this afternoon, start fresh.
* **Pick the [model](/docs/government/desktop/models) before you start.** For simple work, choose a [smaller model](https://platform.claude.com/docs/en/models/overview#latest-models-comparison) or a lower **Effort** level in Claude Desktop's model picker. Changing the model or **Effort** level partway through a long conversation can use extra allowance.
* **Point Claude to the part you need.** Paste only the paragraphs you need. If you attach a long file, tell Claude which section to read.
* **Say what you need in the first message.** Tell Claude what you want, who it's for, and how long it should be. That saves you from going back and forth.
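
To see why starting fresh helps, here is a simplified sketch. It assumes every exchange adds the same amount of text (one unit), and it counts the text read when each message rereads everything so far. Real usage is not calculated this simply, and `total_reading` is a hypothetical name.

```python
def total_reading(messages: int, units_per_exchange: int = 1) -> int:
    """Hypothetical estimate of the text read across one conversation."""
    # Message k reads k units (k - 1 earlier exchanges plus its own).
    return sum(k * units_per_exchange for k in range(1, messages + 1))


one_long = total_reading(20)        # 20 messages in a single conversation
two_short = 2 * total_reading(10)   # the same 20 messages split in two

print(one_long, two_short)  # 210 110
```

Under this assumption, the total grows roughly with the square of the conversation length, so splitting unrelated work into two conversations nearly halves the reading.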

## If you keep hitting limits

Your organization owner can move you to a seat tier with a larger allowance. When an administrator changes your seat tier, the usage you have already accumulated in each window carries over; what changes is the size of the allowance it is measured against. On a self-managed seat tier, your organization owner can also [reset your usage limits](/docs/government/org-admin/users#reset-usage-limits).
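
As a small worked example of that carry-over, the sketch below uses made-up allowance sizes in abstract units. The numbers and the `percent_used` helper are hypothetical and do not reflect any real seat tier.

```python
def percent_used(used: float, allowance: float) -> float:
    """Hypothetical helper: usage as a percentage of the window's allowance."""
    return 100 * used / allowance


used = 80  # accumulated usage carries over when the seat tier changes

before = percent_used(used, allowance=100)  # assumed old tier size
after = percent_used(used, allowance=200)   # assumed larger tier size

print(before, after)  # 80.0 40.0
```

The usage itself stays at 80 units. Only the percentage drops, because it is now measured against a larger allowance.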

## If the page says "No seat tier assigned"

You do not have a seat yet, so there is no allowance to show and you cannot send messages to Claude. Ask your organization owner to assign you one.